# Connectors

## How tool references work

Plugin files use `~~category` as a placeholder for whichever tool the user connects in that category. For example, `~~source control` might mean GitHub, GitLab, or any other version control service with a Model Context Protocol (MCP) server.
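
One way to picture this mapping is as a text substitution. This is a minimal sketch, assuming the user's connections are available as a category-to-tool dictionary. The `resolve_placeholders` function and the sample workflow step are hypothetical and are not necessarily how the plugin resolves references.

```python
import re


def resolve_placeholders(text: str, connected: dict[str, str]) -> str:
    """Hypothetical helper: replace each `~~category` with its connected tool."""
    if not connected:
        return text
    # Category names can contain spaces, so match known names only.
    # Longer names are tried first in case one name is a prefix of another.
    names = sorted(connected, key=len, reverse=True)
    pattern = re.compile("~~(" + "|".join(map(re.escape, names)) + r")(?!\w)")
    # Placeholders with no connected tool never match and are left unchanged.
    return pattern.sub(lambda match: connected[match.group(1)], text)


# Assumption: an illustrative workflow step, not taken from a plugin file.
step = "Open a pull request in ~~source control and post the link to ~~chat."
print(resolve_placeholders(step, {"source control": "GitLab", "chat": "Slack"}))
# Open a pull request in GitLab and post the link to Slack.
```

The same step reads correctly for a user who connects GitHub instead; only the dictionary changes.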

Plugins are **tool-agnostic**: they describe workflows in terms of categories (source control, CI/CD, monitoring, etc.) rather than specific products. The `.mcp.json` file pre-configures specific MCP servers, but any MCP server in the same category can take the place of a pre-configured one.
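
As a rough illustration, switching products within a category could be a configuration-only change. This sketch assumes `.mcp.json` lists servers under a top-level `mcpServers` key with `type` and `url` fields. That layout, the server names, the URLs, and the `swap_server` function are all assumptions, so check them against the actual file.

```python
import json


def swap_server(config_text: str, old: str, new: str, entry: dict) -> str:
    """Hypothetical helper: replace one server entry with another."""
    config = json.loads(config_text)
    servers = config["mcpServers"]  # Assumption: top-level key name.
    servers.pop(old, None)  # Remove the old entry if it is present.
    servers[new] = entry
    return json.dumps(config, indent=2)


# Assumption: field names and URLs below are placeholders, not real endpoints.
original = json.dumps({
    "mcpServers": {
        "slack": {"type": "http", "url": "https://chat.example.com/mcp"},
        "github": {"type": "http", "url": "https://github.example.com/mcp"},
    }
})
updated = swap_server(
    original,
    old="github",
    new="gitlab",
    entry={"type": "http", "url": "https://gitlab.example.com/mcp"},
)
print(sorted(json.loads(updated)["mcpServers"]))
# ['gitlab', 'slack']
```

Workflow files that refer to `~~source control` would not need to change, since they never name the product.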

## Connectors for this plugin

| Category | Placeholder | Included servers | Other options |
|----------|-------------|-----------------|---------------|
| Chat | `~~chat` | Slack | Microsoft Teams |
| Source control | `~~source control` | GitHub | GitLab, Bitbucket |
| Project tracker | `~~project tracker` | Linear, Asana, Atlassian (Jira/Confluence) | Shortcut, ClickUp |
| Knowledge base | `~~knowledge base` | Notion | Confluence, Guru, Coda |
| Monitoring | `~~monitoring` | Datadog | New Relic, Grafana, Splunk |
| Incident management | `~~incident management` | PagerDuty | Opsgenie, incident.io, FireHydrant |
| CI/CD | `~~CI/CD` | None | CircleCI, GitHub Actions, Jenkins, Buildkite |
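
The table can also be read as a lookup for finding placeholders that still need a server. In this minimal sketch, the data comes from the "Placeholder" and "Included servers" columns, while `INCLUDED`, `uncovered`, and the `extra` argument are hypothetical names introduced for illustration.

```python
# Hypothetical structure: placeholder -> included servers, copied from the table.
INCLUDED = {
    "~~chat": ["Slack"],
    "~~source control": ["GitHub"],
    "~~project tracker": ["Linear", "Asana", "Atlassian"],
    "~~knowledge base": ["Notion"],
    "~~monitoring": ["Datadog"],
    "~~incident management": ["PagerDuty"],
    "~~CI/CD": [],
}


def uncovered(extra: dict[str, list[str]]) -> list[str]:
    """Hypothetical helper: list placeholders with no included or user-added server."""
    return [
        placeholder
        for placeholder, servers in INCLUDED.items()
        if not servers and not extra.get(placeholder)
    ]


print(uncovered({}))  # ['~~CI/CD']
print(uncovered({"~~CI/CD": ["Jenkins"]}))  # []
```

`~~CI/CD` is the only placeholder without an included server, so it stays uncovered until the user connects one.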
