# Engineering Plugin

A software engineering plugin designed primarily for [Cowork](https://claude.com/product/cowork), Anthropic's agentic desktop application, though it also works in Claude Code. It helps with standups, code review, architecture decisions, incident response, debugging, and technical documentation. Any engineering team can use it: it works standalone from the input you provide, and it is supercharged when you connect your source control, project tracker, and monitoring tools.

## Installation

```bash
claude plugin marketplace add anthropics/knowledge-work-plugins
claude plugin install engineering@knowledge-work-plugins
```

## Commands

Explicit workflows you invoke with a slash command:

| Command | Description |
|---|---|
| `/standup` | Generate a standup update from your recent activity: commits, PRs, tickets, and chat |
| `/review` | Review code changes for security, performance, style, and correctness |
| `/debug` | Run a structured debugging session: reproduce, isolate, diagnose, and fix |
| `/architecture` | Create or evaluate architecture decisions in Architecture Decision Record (ADR) format, with trade-off analysis |
| `/incident` | Run an incident response workflow: triage, communicate, mitigate, and write a postmortem |
| `/deploy-checklist` | Build a pre-deployment checklist: verify tests, review changes, check dependencies, and confirm the rollback plan |

All commands work **standalone** (paste code, describe your system, or upload files) and are **supercharged** by Model Context Protocol (MCP) connectors.

## Skills

Domain knowledge Claude uses automatically when relevant:

| Skill | Description |
|---|---|
| `code-review` | Review code for bugs, security issues, performance, and maintainability |
| `incident-response` | Triage and manage production incidents: status updates, runbooks, and postmortems |
| `system-design` | Design systems and services: architecture diagrams, API design, and data modeling |
| `tech-debt` | Identify, categorize, and prioritize technical debt, then build a remediation plan |
| `testing-strategy` | Design test strategies (unit, integration, and end-to-end coverage) and create test plans |
| `documentation` | Write and maintain technical documentation: READMEs, API docs, runbooks, and onboarding guides |

## Example Workflows

### Morning Standup

```
/standup
```

If your tools are connected, Claude pulls your recent commits, PR activity, and ticket updates. Otherwise, describe what you worked on and Claude formats it as a standup update.
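
Without a source control connector, one way to describe your work is to paste your recent commits. Here is a minimal sketch, assuming you run it inside a Git repository with `user.email` configured. The `standup_notes` helper is hypothetical and not part of the plugin.

```bash
# Hypothetical helper (not part of the plugin): list your own recent commits.
# Assumes the current directory is a Git repo and user.email is configured.
standup_notes() {
  # $1 is any date expression Git accepts; it defaults to "yesterday".
  git --no-pager log --all --no-merges \
    --author="$(git config user.email)" \
    --since="${1:-yesterday}" \
    --format='- %h %s'   # one bullet per commit: short hash and subject
}
```

Run `standup_notes` (or `standup_notes "3 days ago"` on a Monday) and paste the output after `/standup`.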

### Code Review

```
/review https://github.com/org/repo/pull/123
```

Share a PR link, paste a diff, or point to files. Get a structured review covering security, performance, correctness, and style.
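
If there is no PR link yet, you can generate the diff locally and paste it. This sketch assumes your base branch is `main`; the `review_diff` helper is hypothetical and not part of the plugin.

```bash
# Hypothetical helper (not part of the plugin): print this branch's changes.
review_diff() {
  base="${1:-main}"   # assumption: the base branch is main unless you pass another
  # Three dots compare HEAD against its merge base with the base branch.
  git --no-pager diff "${base}...HEAD"
}
```

For example, `review_diff > review.diff` writes a file you can paste or upload. The three-dot form leaves out commits that landed on the base branch after you branched, so the review covers only your own changes.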

### Debugging an Issue

```
/debug Users are getting 500 errors on the checkout page
```

Work through the problem systematically with Claude: reproduce, isolate, diagnose, and fix.
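
Without a monitoring connector, a short error summary gives the isolate step something concrete to start from. The sketch below counts server errors per path, assuming an access log in Common or Combined Log Format. The `count_5xx` helper is hypothetical and not part of the plugin.

```bash
# Hypothetical helper (not part of the plugin): count 5xx responses per path.
# Assumes Common/Combined Log Format: field 7 is the path, field 9 the status.
count_5xx() {
  # Reads the files given as arguments, or stdin when none are given.
  awk '$9 ~ /^5[0-9][0-9]$/ { n[$9 " " $7]++ }
       END { for (k in n) print n[k], k }' "$@" |
    sort -rn   # most frequent first
}
```

Each output line holds a count, a status code, and a path. Run it as `count_5xx access.log` (a placeholder file name) and paste the top few lines after `/debug`.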

### Architecture Decision

```
/architecture Should we use a message queue or direct API calls between services?
```

Get a structured ADR with options analysis, trade-offs, and a recommendation.

### Incident Response

```
/incident The payments service is returning 503s
```

Start an incident workflow: triage severity, draft communications, track the timeline, and generate a postmortem once the incident is resolved.
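
When no incident management tool is connected, timestamped notes make the timeline easier to reconstruct for the postmortem. A minimal sketch follows; the `log_event` helper, the `INCIDENT_LOG` variable, and the default file name are all assumptions, not part of the plugin.

```bash
# Hypothetical helper (not part of the plugin): append a timestamped note.
# INCIDENT_LOG and incident-timeline.txt are illustrative names.
log_event() {
  # UTC timestamps in ISO 8601 form avoid time zone confusion between responders.
  printf '%s %s\n' "$(date -u +%Y-%m-%dT%H:%M:%SZ)" "$*" \
    >> "${INCIDENT_LOG:-incident-timeline.txt}"
}
```

Call it as events happen, for example `log_event "payments service returning 503s"`, then paste the file into the `/incident` session.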

### Pre-Deploy Check

```
/deploy-checklist auth-service v2.3.0
```

Get a customized deployment checklist based on your service and what's changing.
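
To describe what's changing without a source control connector, you can summarize the difference between two releases. This sketch assumes releases are Git tags; the `release_changes` helper is hypothetical and not part of the plugin.

```bash
# Hypothetical helper (not part of the plugin): summarize a release.
# Assumes $1 (previous release) and $2 (new release) are Git tags or other refs.
release_changes() {
  echo "Commits:"
  git --no-pager log --oneline --no-merges "$1..$2"   # in $2 but not in $1
  echo "Files changed:"
  git --no-pager diff --name-status "$1" "$2"         # status letter and path
}
```

For example, `release_changes v2.2.0 v2.3.0` (where `v2.2.0` stands in for your previous tag) produces a summary you can paste after `/deploy-checklist`.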

## Standalone + Supercharged

Every command and skill works without any integrations; connected tools supply context you would otherwise provide by hand:

| What You Can Do | Standalone | Supercharged With |
|-----------------|------------|-------------------|
| Standup updates | Describe your work | Source control, Project tracker, Chat |
| Code review | Paste diff or code | Source control (pull PRs automatically) |
| Debug sessions | Describe the problem | Monitoring (pull logs and metrics) |
| Architecture decisions | Describe the system | Knowledge base (find prior ADRs) |
| Incident response | Describe the incident | Monitoring, Incident management, Chat |
| Deploy checklists | Describe the deploy | CI/CD, Source control |

## MCP Integrations

> If you see unfamiliar placeholders or need to check which tools are connected, see [CONNECTORS.md](CONNECTORS.md).

Connect your tools so commands and skills can pull data directly:

| Category | Examples | What It Enables |
|---|---|---|
| **Source control** | GitHub, GitLab | PR diffs, commit history, branch status |
| **Project tracker** | Linear, Jira, Asana | Ticket status, sprint data, assignments |
| **Monitoring** | Datadog, New Relic | Logs, metrics, alerts, dashboards |
| **Incident management** | PagerDuty, Opsgenie | On-call schedules, incident tracking, paging |
| **Chat** | Slack, Teams | Team discussions, standup channels |
| **Knowledge base** | Notion, Confluence | ADRs, runbooks, onboarding docs |

See [CONNECTORS.md](CONNECTORS.md) for the full list of supported integrations.

## Settings

Create a local settings file at `engineering/.claude/settings.local.json` to personalize:

```json
{
  "name": "Your Name",
  "title": "Software Engineer",
  "team": "Your Team",
  "company": "Your Company",
  "techStack": ["Python", "TypeScript", "PostgreSQL", "AWS"],
  "defaultBranch": "main",
  "deployProcess": "canary"
}
```

If these settings aren't configured, the plugin asks you for them interactively.
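
To see which of these keys your file still lacks, a quick text check is enough. This is a minimal sketch that assumes you run it from the directory containing `engineering/`; the `missing_settings` helper is hypothetical and not part of the plugin.

```bash
# Hypothetical helper (not part of the plugin): print each key not found in the file.
# This is a text match on "key":, not a JSON parser.
missing_settings() {
  file="${1:-engineering/.claude/settings.local.json}"
  for key in name title team company techStack defaultBranch deployProcess; do
    # A missing file counts as every key missing.
    grep -q "\"$key\"[[:space:]]*:" "$file" 2>/dev/null || echo "$key"
  done
}
```

No output means every key is present. To check the JSON syntax as well, run `python3 -m json.tool engineering/.claude/settings.local.json` if Python is available.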
